# What is the Model Context Protocol (MCP)?
Source: https://modelcontextprotocol.io/docs/2026-07-28/getting-started/intro

MCP (Model Context Protocol) is an open-source standard for connecting AI applications to external systems.

Using MCP, AI applications like Claude or ChatGPT can connect to data sources (e.g., local files, databases), tools (e.g., search engines, calculators), and workflows (e.g., specialized prompts), which lets them access key information and perform tasks.

Think of MCP as a USB-C port for AI applications. Just as USB-C provides a standardized way to connect electronic devices, MCP provides a standardized way to connect AI applications to external systems.

![Diagram of MCP as a standardized protocol between AI applications (chat interfaces, IDEs and code editors, and other AI applications) and data sources and tools (data and file systems, development tools, and productivity tools), with bidirectional data flow on both sides](https://mintcdn.com/mcp/bEUxYpZqie0DsluH/images/mcp-simple-diagram.png?fit=max&auto=format&n=bEUxYpZqie0DsluH&q=85&s=35268aa0ad50b8c385913810e7604550)
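
To make the "standardized port" idea concrete, here is a minimal sketch of one message format serving a data source, a tool, and a workflow. It assumes JSON-RPC 2.0 messages and the method names `resources/read`, `tools/call`, and `prompts/get`, none of which this page specifies, so check them against the specification revision you target. The `handle` and `call` functions, the sample data, and the simplified result shapes are hypothetical, and the sketch skips transport, version negotiation, and validation.

```python
import json

# Hypothetical capabilities: one data source, one tool, one workflow prompt.
RESOURCES = {"file:///notes.txt": "Team sync moved to Friday."}
TOOLS = {"add": lambda args: args["a"] + args["b"]}
PROMPTS = {"summarize": "Summarize this text: {text}"}


def handle(raw_request: str) -> str:
    """Hypothetical server side: answer one JSON-RPC 2.0 request."""
    request = json.loads(raw_request)
    method, params = request["method"], request.get("params", {})

    # Assumption: these method names and result shapes approximate MCP's.
    if method == "resources/read":
        uri = params["uri"]
        result = {"contents": [{"uri": uri, "text": RESOURCES[uri]}]}
    elif method == "tools/call":
        value = TOOLS[params["name"]](params["arguments"])
        result = {"content": [{"type": "text", "text": str(value)}]}
    elif method == "prompts/get":
        text = PROMPTS[params["name"]].format(**params["arguments"])
        message = {"role": "user", "content": {"type": "text", "text": text}}
        result = {"messages": [message]}
    else:
        # -32601 is the JSON-RPC 2.0 "Method not found" error code.
        error = {"code": -32601, "message": "Method not found"}
        return json.dumps({"jsonrpc": "2.0", "id": request["id"], "error": error})

    return json.dumps({"jsonrpc": "2.0", "id": request["id"], "result": result})


def call(method: str, params: dict, request_id: int = 1) -> dict:
    """Hypothetical client side: serialize a request and parse the reply."""
    request = {"jsonrpc": "2.0", "id": request_id, "method": method, "params": params}
    return json.loads(handle(json.dumps(request)))


reply = call("tools/call", {"name": "add", "arguments": {"a": 2, "b": 3}})
print(reply["result"]["content"][0]["text"])  # prints 5
```

The client function knows nothing about files, calculators, or prompts. It only speaks the shared message format, which is the part the standard fixes.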

## What can MCP enable?

* Agents can access your Google Calendar and Notion to act as more personalized AI assistants.
* Claude Code can generate an entire web app from a Figma design.
* Enterprise chatbots can connect to multiple databases across an organization, letting users analyze data through chat.
* AI models can create 3D designs in Blender and print them on a 3D printer.
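
The enterprise chatbot case above can be sketched as one application that discovers tools from several servers and routes each call to the server that owns it. This is an in-process simulation rather than real MCP traffic: the `DatabaseServer` class, its `list_tools` and `call_tool` methods, the tool names, and the sample rows are all hypothetical, and tool names are assumed to be unique across servers.

```python
import sqlite3


class DatabaseServer:
    """Hypothetical stand-in for an MCP server that wraps one database."""

    def __init__(self, tool_name: str, setup_sql: str, query_sql: str):
        self._db = sqlite3.connect(":memory:")
        self._db.executescript(setup_sql)  # Load illustrative sample rows.
        self._tool_name = tool_name
        self._query_sql = query_sql

    def list_tools(self) -> list:
        return [self._tool_name]

    def call_tool(self, name: str):
        if name != self._tool_name:
            raise KeyError(name)
        # Each query returns a single value in the first column.
        return self._db.execute(self._query_sql).fetchone()[0]


servers = [
    DatabaseServer(
        "total_sales",
        "CREATE TABLE sales (amount INTEGER); INSERT INTO sales VALUES (120), (80);",
        "SELECT SUM(amount) FROM sales",
    ),
    DatabaseServer(
        "open_tickets",
        "CREATE TABLE tickets (is_open INTEGER); INSERT INTO tickets VALUES (1), (0), (1);",
        "SELECT COUNT(*) FROM tickets WHERE is_open = 1",
    ),
]

# Discovery: map each tool name to its server (assumes unique tool names).
routes = {tool: server for server in servers for tool in server.list_tools()}


def call_tool(name: str):
    """Forward a tool call to whichever server advertised the tool."""
    return routes[name].call_tool(name)


print(call_tool("total_sales"))   # prints 200
print(call_tool("open_tickets"))  # prints 2
```

Adding another database means adding another server to the list; the routing code in the chatbot stays the same.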

## Why does MCP matter?

The benefits of MCP depend on where you sit in the ecosystem.

* **Developers**: MCP reduces development time and complexity when building, or integrating with, an AI application or agent.
* **AI applications or agents**: MCP gives them access to an ecosystem of data sources, tools, and apps, which extends their capabilities and improves the end-user experience.
* **End users**: MCP results in more capable AI applications and agents that can access user data and, when necessary, take actions on the user's behalf.
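
A rough count suggests where the savings for developers come from. As a simplifying assumption, let $A$ be the number of AI applications and $S$ the number of external systems, suppose every application needs every system, and treat each integration as equal effort. The symbols and the sample numbers are illustrative only.

$$
N_{\text{custom}} = A \times S, \qquad N_{\text{MCP}} = A + S
$$

Custom integrations need one connector per application and system pair, while a shared protocol needs one client implementation per application and one server per system. With $A = 5$ and $S = 20$, that is $5 \times 20 = 100$ connectors versus $5 + 20 = 25$ implementations.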

## Broad ecosystem support

MCP is an open protocol supported by a wide range of clients and servers. AI assistants like [Claude](https://claude.com/docs/connectors/building) and [ChatGPT](https://developers.openai.com/api/docs/mcp/), development tools like [Visual Studio Code](https://code.visualstudio.com/docs/copilot/chat/mcp-servers), [Cursor](https://cursor.com/docs/context/mcp), and [MCPJam](https://docs.mcpjam.com/getting-started), and many other applications all support MCP, making it easy to build once and integrate everywhere.
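
As a small sketch of "build once and integrate everywhere", the snippet below registers the same local server with two clients. The server name `notes`, the script `notes_server.py`, and the `client_config` helper are hypothetical. The top-level keys (`servers` for Visual Studio Code, `mcpServers` for Cursor) and the `type` field are assumptions, so confirm them in each client's linked documentation.

```python
import json

# Hypothetical server: written once, launched the same way by every client.
SERVER_NAME = "notes"
LAUNCH = {"command": "python", "args": ["notes_server.py"]}


def client_config(top_level_key: str, **extra: str) -> str:
    """Hypothetical helper: wrap the shared launch details in a client's layout."""
    entry = {**extra, **LAUNCH}
    return json.dumps({top_level_key: {SERVER_NAME: entry}}, indent=2)


# Assumption: these keys match what each client expects in its config file.
vscode_config = client_config("servers", type="stdio")
cursor_config = client_config("mcpServers")

print(vscode_config)
print(cursor_config)
```

Only the thin configuration wrapper differs between clients; the server itself does not change.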

## Start building

* [Build servers](/docs/2026-07-28/develop/build-server): Create MCP servers to expose your data and tools.
* [Build clients](/docs/2026-07-28/develop/build-client): Develop applications that connect to MCP servers.
* [Build MCP Apps](/extensions/apps/overview): Build interactive apps that run inside AI clients.

## Learn more

* [Architecture](/docs/2026-07-28/learn/architecture): Learn the core concepts and architecture of MCP.
* [Security](/docs/2026-07-28/tutorials/security/security_best_practices): Understand the security considerations and best practices for MCP.

## Community

* [Contributing](/community/contributing): Learn how to get involved and contribute to MCP.